Claude in Production: Executive Briefings
Live briefings for technology and security leaders on what it takes to run Claude safely at enterprise scale.
A webinar series from Anthropic for executives and the leaders who work alongside them. Each briefing takes on one question an organization faces when it puts AI models and agents into production: how to run the rollout with visibility into how Claude is used, how to think about cybersecurity in the era of large language models (LLMs), how safeguards work, and how to evaluate the newest Claude models. The speakers are the people who do the work: Anthropic’s security and product leaders, our researchers, and guests from customer and partner organizations.
Four sessions are scheduled this fall, starting September 18. Each runs live with audience Q&A. Register once, and we will send you the details for every session, plus the recording of any session you cannot join live.
Other series
More webinar series from Anthropic experts and the teams building with Claude in production.
Guest Lecture Series: Leadership in Engineering
Lessons on leading engineering teams, roadmap decisions, and career paths in the AI era.
Build faster with Claude on Google Cloud
This technical webinar series from Anthropic and Google Cloud is built for developers who want to move from prototype to…
From manual coding to multi-agent orchestration
No matter where you are in your journey, this series has you covered. Get started with Claude Code in an hour, scale your team…