From manual coding to multi-agent orchestration
Whether you’re new to Claude Code or already using it across a team, this series has you covered. Get started in an hour, scale up your team with agentic coding patterns, and see what an advanced Claude Code implementation could look like for your organization.
You’ll walk through workflows the Claude Code team actually uses, hear about new releases from the people who shipped them, and get direct answers to your questions.
Learn how to:
- Build a persistent, project-aware setup with CLAUDE.md, smart prompting, and structured workflows
- Control Claude’s behavior with CLAUDE.md and Hooks
- Run multiple Claude instances in parallel for major productivity gains
- Embed Claude Code across your software development lifecycle (SDLC), from feature research to CI/CD
- Use our latest features the same way the Claude Code team does
Register once and we’ll add you to every session. Recordings will be shared, so don’t worry if you can’t make it live.
Other series
More webinar series from Anthropic experts and the teams building with Claude in production.
Guest Lecture Series: Leadership in Engineering
Lessons on leading engineering teams, roadmap decisions, and career paths in the AI era.
Claude in Production: Executive Briefings
Live briefings for technology and security leaders on what it takes to run Claude safely at enterprise scale.
Build faster with Claude on Google Cloud
This technical webinar series from Anthropic and Google Cloud is built for developers who want to move from prototype to…