Build faster with Claude on Google Cloud
This technical webinar series from Anthropic and Google Cloud is built for developers who want to move from prototype to production. Each session covers a specific implementation topic, with live demos and answers to developers' most common questions.
Sign up once, and we will send you details for each upcoming session. New topics are added throughout the year.
What each session covers
- Live technical demonstrations
- Implementation patterns for building production-ready Claude applications on Google Cloud
- Answers to the developer community's top questions
Webinars
- On demand: Building agents with Claude on Google Cloud’s Vertex AI
- On demand: Deploying multi-agent systems using MCP and A2A with Claude on Vertex AI
- On demand: Building with Advanced Agent Capabilities for Claude on Vertex AI
- On demand: Ship Code Faster with Claude Code on Vertex AI
- On demand: Claude on Google Cloud: Monitoring and Securing Agents at Scale
- On demand: How to control costs and show ROI for Claude Code on Google Cloud
Other series
More webinar series from Anthropic experts and the teams building with Claude in production.
- Guest Lecture Series: Leadership in Engineering
  Lessons on leading engineering teams, roadmap decisions, and career paths in the AI era.
- Claude in Production: Executive Briefings
  Live briefings for technology and security leaders on what it takes to run Claude safely at enterprise scale.
- From manual coding to multi-agent orchestration
  No matter where you are in your journey, this series has you covered. Get started with Claude Code in an hour, scale your team…