Claude Resources

Claude Startup Webinars

Live monthly sessions for Claude Startups members.

Once a month, the Anthropic team and partners take an in-depth look at a topic startups are working through, from evals to cost control. Each session is a short presentation followed by live Q&A.

Webinars

  • Nov 9, 2026 · Evals for AI Agents: How to Get the Most Out of Every New Model
  • Dec 10, 2026 · Building an AGI-Pilled Company

Other series

More webinar series from Anthropic experts and the teams building with Claude in production.

Guest Lecture Series: Leadership in Engineering
Webinar series · 4 webinars

Lessons on leading engineering teams, roadmap decisions, and career paths in the AI era.

Claude in Production: Executive Briefings
Webinar series · 2 webinars

Live briefings for technology and security leaders on what it takes to run Claude safely at enterprise scale.

Build faster with Claude on Google Cloud
Webinar series · 6 webinars

This technical webinar series from Anthropic and Google Cloud is built for developers who want to move from prototype to…

From manual coding to multi-agent orchestration
Webinar series · 3 webinars

No matter where you are in your journey, this series has you covered. Get started with Claude Code in an hour, scale your team…

© 2026 Anthropic PBC
