Guest Lecture Series: Leadership in Engineering
Lessons on leading engineering teams, roadmap decisions, and career paths in the AI era.
This webinar series is built for engineering leaders whose roles are changing with AI, from how they plan roadmaps to how they make decisions. We've invited leaders who have built and scaled engineering organizations at some of the world's most influential technology companies to share the lessons that have helped them lead through that shift. Each talk is followed by open discussion. Views expressed are the speakers' own, not Anthropic's.
What each session covers
- Lessons from leaders running large engineering teams today
- Clear learning objectives you can evaluate, apply, or debate
- Open discussion and Q&A with the speaker
Other series
More webinar series from Anthropic experts and the teams building with Claude in production.
Claude in Production: Executive Briefings
Live briefings for technology and security leaders on what it takes to run Claude safely at enterprise scale.
Build faster with Claude on Google Cloud
This technical webinar series from Anthropic and Google Cloud is built for developers who want to move from prototype to…
From manual coding to multi-agent orchestration
No matter where you are in your journey, this series has you covered. Get started with Claude Code in an hour, scale your team…